# shopping-agent/runtime-agent-sdk (package `shopping_agent_sdk`)

The shopping agent on the [Claude Agent SDK](https://pypi.org/project/claude-agent-sdk/).
The SDK runs the loop, caching, and skill loading; this package supplies the same static
prompt, skills, tool contracts, and executor as `../runtime-messages-api/`, plus a console.
Choose it when your host consumes finished turns and you want to build on the SDK's loop.

```
                 Claude Code CLI, started by the SDK
                 loop · caching · Skill tool reading .claude/skills/<flow>/SKILL.md
                            │  mcp__storefront__* calls
                            ▼
   your process   shopping_tools.py: in-process MCP server over ShoppingToolExecutor
                  agent.py: make_options() builds the options; run_turn() sends and collects
                  StorefrontBackend: MockRetail by default; yours in production
```

## Setup

`scripts/install.sh` installs this package with its dependencies; `claude-agent-sdk` bundles
the CLI it starts. For credentials, set `ANTHROPIC_API_KEY` or use an already authenticated
Claude Code installation. For other platforms, see [`docs/deployment.md`](../../docs/deployment.md).

## Run

```bash
python shopping-agent/runtime-agent-sdk/main.py                       # chat with the mock store
python shopping-agent/runtime-agent-sdk/main.py --once "a light tent for two under $250"
```

The console prints the reply, each presentation payload as JSON, the tools called, and
the cost. In code:

```python
from claude_agent_sdk import ClaudeSDKClient
from shopping_agent_sdk import make_options, run_turn

options, toolset = make_options(backend=MyStorefrontBackend())   # backend defaults to the mock
async with ClaudeSDKClient(options=options) as client:
    result = await run_turn(client, "I need a tent for two people", toolset=toolset)
    result.text          # the reply
    result.ui            # [{"component": ..., "payload": ...}] to render
    result.tool_calls    # tool names in call order
```
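
A host has to turn `result.ui` into something visible. A minimal sketch, using only the
`component`/`payload` shape; `render_ui` is a hypothetical helper.

```python
import json
from typing import Any, Callable


def render_ui(ui: list[dict[str, Any]],
              renderers: dict[str, Callable[[Any], str]]) -> list[str]:
    """Hypothetical helper: render each item, falling back to JSON for unknown components."""
    rendered = []
    for item in ui:
        render = renderers.get(item["component"])
        payload = item["payload"]
        rendered.append(render(payload) if render else json.dumps(payload, sort_keys=True))
    return rendered


# Add one entry per `component` string your host renders.
renderers: dict[str, Callable[[Any], str]] = {}
lines = render_ui(result.ui, renderers)
```

The JSON fallback keeps a component the host does not know yet from being dropped silently.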

`make_options` also takes `config`, `session_id`, `user_id`, `max_turns`, and `skills_dir` (a
project's own skills directory in place of `../skills`). The toolset it returns
holds the session's provenance state and an in-memory `MemoryStore`; a host with durable
memory constructs `ShoppingToolset(memory_store=...)` itself and builds the options the way
`agent.py` does.
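
One way a host might fill in those arguments per session, as a sketch: `session_kwargs` is
hypothetical, and the turn limit of 12 is a sample value; check `agent.py` for the accepted
types.

```python
from pathlib import Path
from typing import Any, Optional
from uuid import uuid4


def session_kwargs(user_id: str, skills_dir: Optional[Path] = None) -> dict[str, Any]:
    """Hypothetical helper: keyword arguments for one make_options call."""
    kwargs: dict[str, Any] = {
        "user_id": user_id,
        "session_id": uuid4().hex,
        "max_turns": 12,            # illustrative limit
    }
    if skills_dir is not None:
        # Omitted otherwise, so make_options keeps its ../skills default.
        kwargs["skills_dir"] = skills_dir
    return kwargs
```

Call it as `make_options(**session_kwargs("user-1"))`; each call gets a fresh session ID.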

## What is reused

- Skills: `ensure_project_skills` links `../skills/*` into this directory's gitignored
  `.claude/skills/`, and the options allow the `Skill` tool for those names. The static
  prompt from `shopping_agent.prompt` carries the same skill index, plus `SKILL_TOOL_ADAPTER`
  (`commerce_common/agent_sdk.py`), which points the model at `Skill` instead of `load_skill`.
- Tools: `shopping_tools.py` registers every contract in `shopping_agent.tools.registry`
  except `load_skill`, descriptions and schemas included, and executes each call through
  `ShoppingToolExecutor`. The options allow-list those names under `permission_mode="dontAsk"`
  and mount no built-in tool besides `Skill`.
- Backend: any `StorefrontBackend`, passed to `make_options`.
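
The skill linking and the tool allow-list can be sketched as follows. `link_skills` and
`allowed_tool_names` are hypothetical stand-ins, not the package's code; the sketch uses
symlinks and lists only the MCP tool names, while the options also allow the `Skill` tool
for the linked skill names.

```python
from pathlib import Path
from typing import Iterable


def link_skills(source: Path, project: Path) -> list[str]:
    """Hypothetical: symlink each skill directory into <project>/.claude/skills/."""
    target = project / ".claude" / "skills"
    target.mkdir(parents=True, exist_ok=True)
    names = []
    for skill in sorted(source.iterdir()):
        if not (skill / "SKILL.md").is_file():
            continue  # the Skill tool reads .claude/skills/<flow>/SKILL.md
        link = target / skill.name
        if not (link.is_symlink() or link.exists()):  # safe to run on every start
            link.symlink_to(skill.resolve(), target_is_directory=True)
        names.append(skill.name)
    return names


def allowed_tool_names(contracts: Iterable[str]) -> list[str]:
    """Hypothetical: every contract except load_skill, with the MCP prefix."""
    return [
        f"mcp__storefront__{name}" for name in contracts if name != "load_skill"
    ]
```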

## What differs from the Messages API runtime

- **UI arrives after the turn.** Presentation payloads are collected on the toolset and
  returned in `result.ui`; there is no partial-card stream.
- **Earlier models are grounded by the host.** `run_turn` runs the reads the grounding rules
  call for and appends the results to the message; the terms rule stays a prompt rule.
- **Turn close is a hook.** On an earlier model, a post-tool-batch hook ends the turn on its
  chips; on an older CLI the model writes a closing line instead.
- **No Session context block.** The profile, saved memory, and cart arrive in the
  `get_preferences` result, and two tool descriptions are adapted to say so.
- **Not applied here.** Memory extraction (call `toolset.memory` from the host), `thinking_mode`
  (the effort is passed as `options.effort` instead), and `enable_web_search` (add the CLI's
  web tool instead).
- **No stray context.** `make_options` stops the CLI from loading any `CLAUDE.md` above the
  working directory.
- **Messages go as written.** `make_options` sets `verbatim_prompts` and turns file mentions
  off, so the CLI sends user text to the model unchanged.
- **Platform selection.** The CLI's environment selects the platform; see [`docs/deployment.md`](../../docs/deployment.md).

## Tests

`pytest shopping-agent/runtime-agent-sdk/tests` calls the registered tools in-process and
needs no credentials. The suite also compares the registered tool surface with
`shopping_agent.tools.registry`, so it fails if this package drifts behind the core.
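
At the level of tool names, that comparison is a set difference. A minimal sketch, assuming
both sides can be listed as plain names; `surface_drift` and `new_tool` are hypothetical, and
the real suite may check more than names.

```python
from typing import Iterable


def surface_drift(core: Iterable[str], registered: Iterable[str]) -> tuple[set[str], set[str]]:
    """Hypothetical: return (missing from this runtime, unknown to the core)."""
    expected = set(core) - {"load_skill"}  # replaced by the Skill tool in this runtime
    actual = set(registered)
    return expected - actual, actual - expected


# A contract added to the core but not registered here shows up as missing.
missing, extra = surface_drift(
    core=["get_preferences", "load_skill", "new_tool"],  # new_tool is made up
    registered=["get_preferences"],
)
```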
